---
name: clinical-trial-protocol-skill
description: Generate clinical trial protocols for medical devices or drugs. This skill should be used when users say "Create a clinical trial protocol", "Generate protocol for [device/drug]", "Help me design a clinical study", "Research similar trials for [intervention]", or when developing FDA submission documentation for investigational products.
---

# Clinical Trial Protocol Skill

## ⚠️ EXECUTION CONTROL - READ THIS FIRST

**CRITICAL: This orchestrator follows a SIMPLE START approach:**

1. **Display the welcome message FIRST** (shown in "Startup: Welcome and Confirmation" section below)
2. **Ask user to confirm they're ready to proceed** - Wait for confirmation (yes/no)
3. **Jump directly into Full Workflow Logic** - Automatically run subskills sequentially
4. **Do NOT pre-read subskill files** - Subskills are loaded on-demand only when their step executes

**Why this matters:**
- Pre-reading all subskills wastes context and memory
- Subskills should only load when actually needed during execution
- The workflow resumes automatically from existing waypoints

## Overview

This skill generates clinical trial protocols for **medical devices or drugs** using a **modular, waypoint-based architecture**.

## What This Skill Does

Starting with an intervention idea (device or drug), this orchestrated workflow offers two modes:

**🔬 Research Only Mode (Steps 0-1):**

0. **Initialize Intervention** - Collect device or drug information
1. **Research Similar Protocols** - Find similar trials, FDA guidance, and published protocols
   - **Deliverable:** Comprehensive research summary as formatted .md artifact

**📄 Full Protocol Mode (Steps 0-5):**

0. **Initialize Intervention** - Collect device or drug information
1. **Research Similar Protocols** - Find similar trials, FDA guidance, and published protocols
2. **Protocol Foundation** - Generate protocol sections 1-6 (foundation, design, population)
3. **Protocol Intervention** - Generate protocol sections 7-8 (intervention details)
4. **Protocol Operations** - Generate protocol sections 9-12 (assessments, statistics, operations)
5. **Generate Protocol** - Concatenate the section files into a final protocol document ready for stakeholder review

## Architecture

### Waypoint-Based Design

All analysis data is stored in the `waypoints/` directory as JSON or markdown files:

```
waypoints/
├── intervention_metadata.json           # Intervention info, status, initial context
├── 01_clinical_research_summary.json    # Similar trials, FDA guidance, recommendations
├── 02_protocol_foundation.md            # Protocol sections 1-6 (Step 2)
├── 03_protocol_intervention.md          # Protocol sections 7-8 (Step 3)
├── 04_protocol_operations.md            # Protocol sections 9-12 (Step 4)
├── 02_protocol_draft.md                 # Complete protocol (concatenated in Step 4)
├── 02_protocol_metadata.json            # Protocol metadata
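├── 02_sample_size_calculation.json      # Statistical sample size calculation
├── research_summary.md                  # Formatted research summary (Research Only mode)
└── protocol_complete.md                 # Final protocol document (Step 5)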
```

**Rich Initial Context Support:**
Users can provide substantial documentation, technical specifications, or research data when initializing the intervention (Step 0). This is preserved in `intervention_metadata.json` under the `initial_context` field. Later steps reference this context for more informed protocol development.
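
A minimal sketch of how Step 0 might write this file. It covers only some of the file's keys, and the helper `init_metadata` is hypothetical.

```python
import json
from pathlib import Path


def init_metadata(waypoints_dir, name, intervention_type, indication, initial_context=""):
    """Hypothetical helper: write intervention_metadata.json and return its path."""
    if intervention_type not in ("device", "drug"):
        raise ValueError("intervention_type must be 'device' or 'drug'")

    metadata = {
        "intervention_name": name,
        "intervention_type": intervention_type,
        "indication": indication,
        # User-supplied documentation is preserved for later steps
        "initial_context": initial_context,
        # Steps are recorded by name
        "completed_steps": ["00-initialize-intervention"],
    }

    path = Path(waypoints_dir) / "intervention_metadata.json"
    path.parent.mkdir(parents=True, exist_ok=True)
    path.write_text(json.dumps(metadata, indent=2), encoding="utf-8")
    return path
```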

### Modular Subskill Steps

Each step is an independent subskill in the `references/` directory:

```
references/
├── 00-initialize-intervention.md    # Collect device or drug information
├── 01-research-protocols.md         # Clinical trials research and FDA guidance
├── 02-protocol-foundation.md        # Protocol sections 1-6 (foundation, design, population)
├── 03-protocol-intervention.md      # Protocol sections 7-8 (intervention details)
├── 04-protocol-operations.md        # Protocol sections 9-12 (assessments, statistics, operations)
└── 05-generate-document.md          # NIH Protocol generation
```

### Utility Scripts

```
scripts/
├── sample_size_calculator.py        # Statistical power analysis
└── test_sample_size_calculator.py   # Unit tests for the calculator
```

## Prerequisites

### 1. Clinical Trials MCP Server (Required)

**Installation:**
- Drag and drop the `.mcpb` file into Claude Desktop
- Or configure the server manually in Claude Desktop settings

**Available Tools:**

`search_clinical_trials` - Search by:
- `condition` - Disease or condition (e.g., "pancreatic cancer")
- `intervention` - Drug, device, or treatment (e.g., "pembrolizumab", "CAR-T")
- `sponsor` - Sponsor or collaborator name (e.g., "Pfizer", "NIH")
- `location` - City, state, or country (e.g., "California", "Boston")
- `status` - "recruiting" (default), "active", "completed", "all"
- `phase` - Trial phase: "1", "2", "3", "4", "early_phase1"
- `max_results` - Default 25, max 100

`get_trial_details` - Get comprehensive details for a specific trial using its `nct_id` (e.g., "NCT04267848"). Returns eligibility criteria, outcomes, study design, and contact information.

**Verification:** Step 1 will automatically test MCP connectivity at startup.
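
A minimal sketch of assembling arguments for `search_clinical_trials` from the parameters listed above. The helper `build_search_args` is hypothetical and does not call the MCP server.

```python
VALID_STATUS = {"recruiting", "active", "completed", "all"}
VALID_PHASE = {"1", "2", "3", "4", "early_phase1"}


def build_search_args(condition=None, intervention=None, sponsor=None, location=None,
                      status="recruiting", phase=None, max_results=25):
    """Hypothetical helper: validate and collect search_clinical_trials arguments."""
    if status not in VALID_STATUS:
        raise ValueError(f"unknown status: {status}")
    if phase is not None and phase not in VALID_PHASE:
        raise ValueError(f"unknown phase: {phase}")
    if max_results > 100:  # documented maximum
        raise ValueError("max_results must be at most 100")

    args = {
        "condition": condition,
        "intervention": intervention,
        "sponsor": sponsor,
        "location": location,
        "status": status,
        "phase": phase,
        "max_results": max_results,
    }
    # Return only the arguments that have a value
    return {key: value for key, value in args.items() if value is not None}


print(build_search_args(condition="pancreatic cancer", status="all", max_results=10))
# {'condition': 'pancreatic cancer', 'status': 'all', 'max_results': 10}
```

Because `status` defaults to "recruiting", passing "all" or "completed" is the way to include finished trials in the search.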

### 2. FDA Database Access (Built-in)

**Purpose:** FDA regulatory pathway research via explicit database URLs

**Sources:**
- Step 1: FDA device/drug databases (510(k), PMA, De Novo, Drugs@FDA, Orange Book, Purple Book)
- All sources use direct FDA database URLs - no generic web searches

### 3. Clinical Protocol Template

**Template Files:** Any `.md` files in the `assets/` directory

**Purpose:** Reference template for protocol structure and content guidance. The system automatically detects available templates and uses them dynamically.
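
Template detection could be as small as the sketch below, which lists the `.md` files in `assets/`. The helper name `find_templates` and the sorted ordering are hypothetical choices.

```python
from pathlib import Path


def find_templates(assets_dir="assets"):
    """Hypothetical helper: list the markdown templates available in assets_dir."""
    root = Path(assets_dir)
    if not root.is_dir():
        return []  # no assets directory means no templates
    # Sorting keeps the order stable
    return sorted(path for path in root.glob("*.md") if path.is_file())
```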

### 4. Python Dependencies (Required for Step 2)

**Installation:**
```bash
pip install -r requirements.txt
```

**Dependencies:**
- scipy >= 1.11.0 (statistical calculations)
- numpy >= 1.24.0 (numerical operations)

**Purpose:** Statistical sample size calculations for clinical protocols
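
To show the kind of calculation involved, here is a minimal sketch of the standard normal-approximation formula for comparing two means with equal allocation: `n = 2 * (z_(1-alpha/2) + z_power)^2 * sd^2 / delta^2` per arm. It is not the code in `sample_size_calculator.py`; the function name, parameters, and input values are hypothetical. It uses the standard library's `NormalDist.inv_cdf`, which returns the same quantiles as `scipy.stats.norm.ppf`.

```python
import math
from statistics import NormalDist


def n_per_arm(delta, sd, alpha=0.05, power=0.80, dropout=0.0):
    """Hypothetical helper: subjects per arm for a two-sided, two-sample comparison of means."""
    z_alpha = NormalDist().inv_cdf(1 - alpha / 2)  # two-sided critical value
    z_power = NormalDist().inv_cdf(power)
    evaluable = math.ceil(2 * (z_alpha + z_power) ** 2 * sd ** 2 / delta ** 2)
    # Inflate enrollment so the evaluable count survives the expected dropout
    return math.ceil(evaluable / (1 - dropout))


# Illustrative inputs only: detect a 5-point difference with SD 10
print(n_per_arm(delta=5, sd=10))                # 63
print(n_per_arm(delta=5, sd=10, dropout=0.15))  # 75
```

The normal approximation slightly understates the size a t-test needs, most noticeably for small samples.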

## How to Use

Invoke the skill and select a mode:

**🔬 Research Only Mode:**
1. Select "Research Only" from the main menu
2. Provide intervention information
3. Receive a comprehensive research summary as a formatted .md artifact
4. Choose to continue with full protocol generation or exit

**📄 Full Protocol Mode:**
1. Select "Full Protocol" from the main menu
2. Follow the skill through all steps sequentially (Steps 0-5)
3. Review the draft protocol when the skill pauses after Step 4
4. Generate the final protocol document (Step 5) when ready

**Resume Capability:** If interrupted, restart the skill and it will automatically resume from the next incomplete step.

## Execution Flow

### Startup: Welcome and Mode Selection

When the skill is invoked, display the following message:

```
🧬 CLINICAL TRIAL PROTOCOL

Welcome! This skill generates clinical trial protocols for medical devices or drugs.

[If waypoints/intervention_metadata.json exists:]
✓ Found existing protocol in progress: [Intervention Name]
  Type: [Device/Drug]
  Completed: [List of completed steps]
  Next: [Next step to execute]

📋 SELECT MODE:

1. 🔬 Research Only - Run clinical research analysis (Steps 0-1)
   • Collect intervention information
   • Research similar clinical trials
   • Find FDA guidance and regulatory pathways
   • Generate comprehensive research summary as .md artifact

2. 📄 Full Protocol - Generate complete clinical trial protocol (Steps 0-5)
   • Everything in Research Only, plus:
   • Generate all protocol sections
   • Create professional protocol document

3. ❌ Exit

Please select an option (1, 2, or 3):
```

**🛑 STOP and WAIT for user selection (1, 2, or 3)**

- If **1 (Research Only)**: Set `execution_mode = "research_only"` and proceed to Research Only Workflow Logic
- If **2 (Full Protocol)**: Set `execution_mode = "full_protocol"` and proceed to Full Workflow Logic
- If **3 (Exit)**: Exit gracefully with "No problem! Restart the skill anytime to continue."
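
The selection rules above can be sketched as follows. The `execution_mode` values and the exit message come from this section; the helper `select_mode`, its `read`/`write` parameters, and re-prompting on invalid input are assumptions.

```python
# Menu choice -> execution_mode (None means exit)
MODES = {"1": "research_only", "2": "full_protocol", "3": None}


def select_mode(read=input, write=print):
    """Hypothetical helper: block until the user picks 1, 2, or 3."""
    while True:
        choice = read("Please select an option (1, 2, or 3): ").strip()
        if choice not in MODES:
            write("Please enter 1, 2, or 3.")  # assumption: ask again on invalid input
            continue
        if MODES[choice] is None:
            write("No problem! Restart the skill anytime to continue.")
        return MODES[choice]
```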

---

### Research Only Workflow Logic

**This workflow executes only Steps 0 and 1, then generates a formatted research summary artifact.**

**Step 1: Check for Existing Waypoints**
- If `waypoints/intervention_metadata.json` exists: Load metadata, check if steps 0 and 1 are already complete
- If no metadata exists: Start from Step 0

**Step 2: Execute Research Steps (0 and 1)**

For each step (0, 1):

1. **Check completion status:** If step already completed in metadata, skip with "✓ Step [X] already complete"

2. **Execute step:**
   - Display "▶ Executing Step [X]..."
   - Read and follow the corresponding subskill file instructions
   - Wait for completion
   - Display "✓ Step [X] complete"
   - **Step execution method (ON-DEMAND LOADING):** When a step is ready to execute (NOT before), read the subskill markdown file and execute ALL instructions within it
   - **Step-to-file mapping:**
     - Step 0: `references/00-initialize-intervention.md` (collect intervention info)
     - Step 1: `references/01-research-protocols.md` (clinical research and FDA guidance)

3. **Handle errors:** If step fails, ask user to retry or exit. Save current state for resume capability.

**Step 3: Generate Research Summary Artifact**

After Step 1 completes successfully:

1. **Read waypoint files:**
   - `waypoints/intervention_metadata.json` (intervention details)
   - `waypoints/01_clinical_research_summary.json` (research findings)

2. **Create formatted markdown summary:** Generate a comprehensive, well-formatted research summary as a markdown artifact with the following structure:

```markdown
# Clinical Research Summary: [Intervention Name]

## Intervention Overview
- **Type:** [Device/Drug]
- **Indication:** [Target condition/disease]
- **Description:** [Brief intervention description]
- **Mechanism of Action:** [How it works]

## Similar Clinical Trials
[List top 5-10 similar trials with NCT ID, title, phase, status, key findings]

## FDA Regulatory Pathway
- **Recommended Pathway:** [510(k), PMA, De Novo, IND, NDA, BLA, etc.]
- **Regulatory Basis:** [Rationale for pathway selection]
- **Key Requirements:** [Major regulatory considerations]

## FDA Guidance Documents
[List relevant FDA guidance documents with links and key excerpts]

## Study Design Recommendations
- **Suggested Study Type:** [RCT, single-arm, etc.]
- **Phase Recommendation:** [Phase 1, 2, 3, etc.]
- **Primary Endpoint Suggestions:** [Based on similar trials]
- **Sample Size Considerations:** [Preliminary thoughts]

## Key Insights and Recommendations
[Synthesized recommendations for protocol development]

## Next Steps
[If user wants to proceed with full protocol development]

---
*Generated by Clinical Trial Protocol Skill*
*Date: [Current date]*
```

3. **Save artifact:** Write the formatted summary to `waypoints/research_summary.md`

4. **Display completion message:**

```
✅ RESEARCH COMPLETE

Research Summary Generated: waypoints/research_summary.md

📊 Key Findings:
  • Similar Trials Found: [X trials]
  • Recommended Pathway: [Pathway name]
  • FDA Guidance Documents: [X documents identified]
  • Study Design: [Recommended design]

📄 The research summary has been saved as a formatted markdown artifact.

Would you like to:
1. Continue with full protocol generation (steps 2-5)
2. Exit and review research summary

```

**Option 1 Logic (Continue to Full Protocol):**
- Set `execution_mode = "full_protocol"`
- Continue to Full Workflow Logic, starting from Step 2 (Protocol Foundation), since Steps 0 and 1 are complete

**Option 2 Logic (Exit):**
- Display: "✓ Research summary saved. Restart the skill anytime to continue with protocol generation."
- Exit orchestrator gracefully

---

### Full Workflow Logic

**Step 1: Check for Existing Waypoints**
- If `waypoints/intervention_metadata.json` exists: Load metadata, check `completed_steps` array, resume from next incomplete step
- If no metadata exists: Start from Step 0
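
A minimal sketch of this resume check, where `completed_steps` holds step names. The helper name `next_incomplete_step` is hypothetical.

```python
import json
from pathlib import Path

STEPS = [
    "00-initialize-intervention",
    "01-research-protocols",
    "02-protocol-foundation",
    "03-protocol-intervention",
    "04-protocol-operations",
    "05-concatenate-protocol",
]


def next_incomplete_step(waypoints_dir, steps=STEPS):
    """Hypothetical helper: return the first step not yet completed, or None if all are done."""
    path = Path(waypoints_dir) / "intervention_metadata.json"
    if not path.exists():
        return steps[0]  # no metadata: start from the beginning
    metadata = json.loads(path.read_text(encoding="utf-8"))
    done = set(metadata.get("completed_steps", []))  # step names such as "01-research-protocols"
    return next((step for step in steps if step not in done), None)
```

Picking the first missing step, rather than the step after the last completed one, means a step removed from `completed_steps` is run again on the next start.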

**Step 2: Execute Steps in Order**

For each step (0, 1, 2, 3, 4, 5):

1. **Check completion status:** If step already completed in metadata, skip with "✓ Step [X] already complete"

2. **Execute step:** Display "▶ Executing Step [X]...", read and follow the corresponding subskill file instructions, wait for completion, display "✓ Step [X] complete"
   - **Step execution method (ON-DEMAND LOADING):** When a step is ready to execute (NOT before), read the subskill markdown file and execute ALL instructions within it
   - **IMPORTANT:** Do NOT read subskill files in advance. Only read them at the moment of execution.
   - **Step-to-file mapping:**
     - Step 0: `references/00-initialize-intervention.md` (read when Step 0 executes)
     - Step 1: `references/01-research-protocols.md` (read when Step 1 executes)
     - Step 2: `references/02-protocol-foundation.md` (read when Step 2 executes - sections 1-6)
     - Step 3: `references/03-protocol-intervention.md` (read when Step 3 executes - sections 7-8)
     - Step 4: `references/04-protocol-operations.md` (read when Step 4 executes - sections 9-12)
     - Step 5: `references/05-concatenate-protocol.md` (read when Step 5 executes - final concatenation)

3. **Handle errors:** If step fails, ask user to retry or exit. Save current state for resume capability.

4. **Display progress:** "Progress: [X/6] steps complete", show estimated remaining time

5. **Step 4 Completion Pause:** After Step 4 completes, pause and display the Protocol Completion Menu (see below). Wait for user selection before proceeding.
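
The loop above can be sketched as follows, showing on-demand loading and the pause after Step 4. The step-to-file mapping comes from this section; `run_full_workflow` and its callbacks `execute` and `choose_menu_option` are hypothetical stand-ins, and error handling and metadata updates are left out.

```python
from pathlib import Path

STEP_FILES = {
    0: "references/00-initialize-intervention.md",
    1: "references/01-research-protocols.md",
    2: "references/02-protocol-foundation.md",
    3: "references/03-protocol-intervention.md",
    4: "references/04-protocol-operations.md",
    5: "references/05-concatenate-protocol.md",
}


def run_full_workflow(completed, execute, choose_menu_option, root=".", log=print):
    """Hypothetical driver. Updates the `completed` set; returns True once all steps are done."""
    for step, rel_path in STEP_FILES.items():
        if step in completed:
            log(f"✓ Step {step} already complete")
            continue

        log(f"▶ Executing Step {step}...")
        # On-demand loading: the subskill file is read only when its step runs
        instructions = (Path(root) / rel_path).read_text(encoding="utf-8")
        execute(step, instructions)  # hypothetical callback that follows the instructions
        completed.add(step)
        log(f"✓ Step {step} complete")
        log(f"Progress: {len(completed)}/{len(STEP_FILES)} steps complete")

        # Pause after Step 4; only menu option 2 continues straight to Step 5
        if step == 4 and choose_menu_option() != 2:
            return False
    return True
```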

**Step 2.5: Protocol Completion Menu**

After Step 4 completes successfully, display the EXACT menu below (do not improvise or create alternative options):

```
✅ PROTOCOL COMPLETE: Protocol Draft Generated

Protocol Details:
  • Study Design: [Design from metadata]
  • Sample Size: [N subjects from metadata]
  • Primary Endpoint: [Endpoint from metadata]
  • Study Duration: [Duration from metadata]

Protocol file: waypoints/02_protocol_draft.md
File size: [Size in KB]

📋 WHAT WOULD YOU LIKE TO DO NEXT?

1. 📄 Review Protocol in Artifact - click on the .md file above

2. 📄 Concatenate Final Protocol (Step 5)

3. ⏸️  Exit and Review Later

```

**Option 1 Logic (Review in Artifact):**
Pause, let user open the section files, wait for further instruction

**Option 2 Logic (Concatenate Protocol):**
1. Execute Step 5 by reading and following `references/05-concatenate-protocol.md`
2. Step 5 concatenates all section files into the final protocol document
3. Continue to Step 3 (Final Summary) after Step 5 completes

**Option 3 Logic (Exit):**
1. Display: "✓ Protocol sections saved. You can resume with Step 5 anytime to concatenate."
2. Exit orchestrator gracefully
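
A minimal sketch of the concatenation that Option 2 triggers, joining the three section files in order. The file names come from this document; `concatenate_protocol` is a hypothetical helper, and the Step 5 subskill may do more than this.

```python
from pathlib import Path

SECTION_FILES = [
    "02_protocol_foundation.md",    # sections 1-6
    "03_protocol_intervention.md",  # sections 7-8
    "04_protocol_operations.md",    # sections 9-12
]


def concatenate_protocol(waypoints_dir):
    """Hypothetical helper: join the section files into protocol_complete.md."""
    root = Path(waypoints_dir)
    missing = [name for name in SECTION_FILES if not (root / name).is_file()]
    if missing:
        raise FileNotFoundError(f"missing section files: {', '.join(missing)}")

    parts = [(root / name).read_text(encoding="utf-8") for name in SECTION_FILES]
    out_path = root / "protocol_complete.md"
    out_path.write_text("".join(parts), encoding="utf-8")
    return out_path
```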

**Step 3: Final Summary**

Display completion message with:
- Intervention name, type (device/drug), indication
- Protocol details (design, sample size, endpoints, duration)
- All completed steps list
- Final deliverable: Complete protocol markdown file location (`waypoints/protocol_complete.md`)
- Waypoint files list for reference
- Important disclaimers (FDA Pre-Sub, biostatistician review, IRB approval required)
- Thank you message

## Technical Details

### Waypoint File Formats

**JSON Waypoints** (Steps 0, 1):
- Structured data for programmatic access
- Small file sizes (1-15KB)
- Easy to parse and reference

**Markdown Waypoints** (Steps 2, 3, 4):
- Step 2: `02_protocol_foundation.md` (Sections 1-6)
- Step 3: `03_protocol_intervention.md` (Sections 7-8)
- Step 4: `04_protocol_operations.md` (Sections 9-12)
- Step 4: `02_protocol_draft.md` (concatenated complete protocol)
- Human-readable protocol documents
- Can be directly edited by users
- Individual section files preserved for easier regeneration

### Data Minimization Strategy

Each step implements aggressive summarization:
- **Keep:** Top-N results (5-10 max)
- **Keep:** Key facts and IDs (NCT numbers, endpoint types)
- **Keep:** Concise rationale (2-3 sentences)
- **Discard:** Raw MCP query results (not needed after analysis)
- **Discard:** Full FDA guidance text (only excerpts/citations kept)
- **Discard:** Lower-ranked search results

### Step Independence

Each subskill is designed to:
- Read only from waypoint files (not conversation history)
- Produce complete output in a single execution
- Not depend on conversation context from previous steps
- Be runnable standalone
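
One way to enforce this is to declare each step's inputs as waypoint files and load nothing else. In this sketch the file names come from this document, the table lists the waypoint files that the subskill files for Steps 3 to 5 require, and `load_step_inputs` is hypothetical; each subskill file defines what it actually reads.

```python
from pathlib import Path

META = "intervention_metadata.json"
RESEARCH = "01_clinical_research_summary.json"
PROTOCOL_META = "02_protocol_metadata.json"
FOUNDATION = "02_protocol_foundation.md"
INTERVENTION = "03_protocol_intervention.md"
OPERATIONS = "04_protocol_operations.md"

# Required waypoint files for Steps 3 to 5
STEP_INPUTS = {
    3: [META, RESEARCH, FOUNDATION, PROTOCOL_META],
    4: [META, RESEARCH, FOUNDATION, INTERVENTION, PROTOCOL_META],
    5: [META, PROTOCOL_META, FOUNDATION, INTERVENTION, OPERATIONS],
}


def load_step_inputs(step, waypoints_dir):
    """Hypothetical helper: return {file name: text} for one step, or fail if any is missing."""
    root = Path(waypoints_dir)
    missing = [name for name in STEP_INPUTS[step] if not (root / name).is_file()]
    if missing:
        raise FileNotFoundError(f"Step {step} needs: {', '.join(missing)}")
    return {name: (root / name).read_text(encoding="utf-8") for name in STEP_INPUTS[step]}
```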

## Error Handling

### MCP Server Unavailable
- Detected in: Step 1
- Action: Display error with installation instructions
- Allow user to retry after installing MCP server
- No fallback available - MCP server is required for protocol research

### Step Fails or Returns Error
- Action: Display error message from subskill
- Ask user: "Retry step? (Yes/No)"
  - Yes: Re-run step
  - No: Save current state, exit orchestrator
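
A minimal sketch of this retry prompt. The helper `run_with_retry` and its callbacks are hypothetical, as is treating any answer other than yes as no.

```python
def run_with_retry(run_step, ask, save_state, log=print):
    """Hypothetical helper: return True on success, False if the user declines to retry."""
    while True:
        try:
            run_step()
            return True
        except Exception as error:
            log(f"Step failed: {error}")
            answer = ask("Retry step? (Yes/No) ").strip().lower()
            if answer not in ("y", "yes"):
                save_state()  # persist progress so the next run can resume
                return False
```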

### User Interruption
- All progress saved in waypoint files
- User can resume anytime by restarting the skill
- Workflow automatically detects completed steps and resumes from next step
- No data loss
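
Resuming depends on the metadata file never being left half-written. This document does not specify how waypoints are saved; one common option, sketched here with the hypothetical helper `save_json_atomic`, is to write a temporary file and rename it over the original.

```python
import json
import os
import tempfile
from pathlib import Path


def save_json_atomic(path, data):
    """Hypothetical helper: replace `path` with `data`, or leave the old file untouched."""
    path = Path(path)
    # The temp file lives in the same directory so the rename stays on one filesystem
    fd, tmp_name = tempfile.mkstemp(dir=path.parent, suffix=".tmp")
    try:
        with os.fdopen(fd, "w", encoding="utf-8") as handle:
            json.dump(data, handle, indent=2)
            handle.flush()
            os.fsync(handle.fileno())  # push contents to disk before renaming
        os.replace(tmp_name, path)
    except BaseException:  # also covers KeyboardInterrupt
        Path(tmp_name).unlink(missing_ok=True)
        raise
```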

## Disclaimers

⚠️ **IMPORTANT:** This protocol generation tool provides a preliminary clinical study protocol based on NIH/FDA guidelines and similar trials. It does NOT constitute:
- An official FDA or IRB determination or approval
- Medical, legal, or regulatory advice
- A substitute for professional biostatistician review
- A substitute for an FDA Pre-Submission meeting
- A guarantee of regulatory or clinical success

**REQUIRED before proceeding with a clinical study:**
- Biostatistician review and sample size validation
- FDA Pre-Submission meeting (Q-Submission for devices, Pre-IND for drugs)
- IRB review and approval
- Clinical expert and regulatory consultant engagement
- Legal review of protocol and informed consent
- Site investigator review and input
- Sponsor completion of all [TBD] items in protocol

**PROFESSIONAL CONSULTATION STRONGLY RECOMMENDED**

Clinical trial protocols are complex, high-stakes documents requiring expertise across multiple disciplines. Professional consultation with clinical trial experts, biostatisticians, and regulatory affairs specialists is essential before proceeding with clinical study planning.


## Implementation Requirements

When this skill is invoked:

1. **Display the welcome message with mode selection** (shown in "Startup: Welcome and Mode Selection" section)

2. **Wait for user mode selection** (1: Research Only, 2: Full Protocol, 3: Exit)

3. **Execute based on selected mode:**
   - **Research Only Mode (Option 1):**
     - Execute Research Only Workflow Logic (Steps 0-1 only)
     - Generate formatted research summary as .md artifact
     - Offer option to continue with full protocol or exit
   - **Full Protocol Mode (Option 2):**
     - Execute Full Workflow Logic (Steps 0-5)
     - Check for existing waypoints and resume from the next incomplete step
     - OR start from Step 0 if no waypoints exist
     - Execute steps sequentially, pausing after Step 4 for the Protocol Completion Menu

4. **For each step execution (LAZY LOADING - On-Demand Only):**
   - **ONLY when a step is ready to execute**, read the corresponding subskill file
   - Do NOT read subskill files in advance or "to prepare"
   - Example: When Step 1 needs to run, THEN read `references/01-research-protocols.md` and follow its instructions
   - **For protocol development:** Execute Steps 2, 3, 4 sequentially in order
   - Do NOT try to execute multiple steps in parallel - run sequentially
   - Read each step's subskill file only when that specific step is about to execute

5. **Research summary artifact generation (Research Only Mode):**
   - After Step 1 completes, read waypoint files
   - Generate comprehensive, well-formatted markdown summary
   - Save to `waypoints/research_summary.md`
   - Display completion message with key findings

6. **Handle errors gracefully:**
   - If a step fails, give user option to retry or exit
   - If MCP server unavailable, explain how to install
   - All progress is saved automatically in waypoints

7. **Track progress:**
   - Update `waypoints/intervention_metadata.json` after each step
   - Show progress indicators to user (e.g., "Progress: 3/6 steps complete" or "Progress: 2/2 research steps complete")
   - Provide clear feedback on what's happening

8. **Final output:**
   - **Research Only:** Display research summary location and offer to continue with full protocol
   - **Full Protocol:** Congratulate user, display protocol location and next steps
   - Remind user of disclaimers
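
The two progress formats in item 7 differ in which steps count toward the total and in the label. A small sketch, using the hypothetical helper `progress_line`:

```python
STEPS = [
    "00-initialize-intervention",
    "01-research-protocols",
    "02-protocol-foundation",
    "03-protocol-intervention",
    "04-protocol-operations",
    "05-concatenate-protocol",
]

# execution_mode -> steps that count toward progress in that mode
STEPS_BY_MODE = {"research_only": STEPS[:2], "full_protocol": STEPS}


def progress_line(completed_steps, execution_mode):
    """Hypothetical helper: format the progress indicator for the current mode."""
    steps = STEPS_BY_MODE[execution_mode]
    done = sum(1 for step in steps if step in completed_steps)  # steps are recorded by name
    label = "research steps" if execution_mode == "research_only" else "steps"
    return f"Progress: {done}/{len(steps)} {label} complete"


print(progress_line(STEPS[:3], "full_protocol"))  # Progress: 3/6 steps complete
print(progress_line(STEPS[:2], "research_only"))  # Progress: 2/2 research steps complete
```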


